# Claude Capabilities

Welcome to the Capabilities section of the Claude Cookbooks! This directory contains guides that showcase capabilities where Claude excels. Each guide explores one capability in depth, covering use cases, prompt engineering techniques for optimizing results, and approaches for evaluating Claude's performance.

## Guides

- **[Classification with Claude](./classification/guide.ipynb)**: Learn how to use Claude for classification tasks, especially those with complex business rules and limited training data. This guide walks you through data preparation, prompt engineering with retrieval-augmented generation (RAG), testing, and evaluation.

- **[Retrieval Augmented Generation with Claude](./retrieval_augmented_generation/guide.ipynb)**: Learn how to give Claude domain-specific knowledge using RAG. This guide demonstrates how to build a RAG system from scratch, optimize its performance, and create an evaluation suite. You'll see how techniques like summary indexing and reranking can significantly improve precision, recall, and overall accuracy in question-answering tasks.

- **[Retrieval Augmented Generation with Contextual Embeddings](./contextual-embeddings/guide.ipynb)**: Learn how Contextual Embeddings can improve the performance of your RAG system. Traditional RAG typically splits documents into smaller chunks for efficient retrieval. This works well for many applications, but retrieval can suffer when an individual chunk lacks the context needed to match a query. Contextual Embeddings address this by adding relevant context to each chunk before embedding it. You'll learn how to combine them with semantic search, BM25 search, and reranking.

- **[Summarization with Claude](./summarization/guide.ipynb)**: Explore Claude's ability to summarize and synthesize information from multiple sources. This guide covers multi-shot, domain-based, and chunking techniques, as well as strategies for handling long-form content and multiple documents. We also explore how to evaluate summaries, a partly subjective task where choosing the right approach matters.

- **[Text-to-SQL with Claude](./text_to_sql/guide.ipynb)**: Learn how to generate complex SQL queries from natural language using prompting techniques, self-improvement, and RAG. We also explore how to evaluate and improve the accuracy of the generated queries, with evals that test syntax, data correctness, row count, and more.

- **[Knowledge Graph Construction with Claude](./knowledge_graph/guide.ipynb)**: Build a knowledge graph from unstructured text end to end, covering named entity recognition, relation extraction, entity resolution, and multi-hop querying. This guide uses structured outputs for schema-validated extraction and Claude-driven deduplication in place of string-similarity heuristics.

- **[Content Policy Enforcement with Claude](./content_moderation/guide.ipynb)**: Turn a written content policy into rules a program can enforce. Claude compiles policy prose into validated JSON rules and extracts typed fields from each piece of content (text and images); a deterministic rule engine then produces the verdict with a full audit trail. This guide covers ad creatives, marketplace listings, and community content.
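
To illustrate why adding context to chunks helps retrieval, here is a minimal sketch of the idea behind the Contextual Embeddings guide. It scores chunks with BM25 rather than embeddings so that it needs only the standard library. The sample chunks, the hand-written context strings (standing in for whatever context you generate), the function names, and the `k1` and `b` values are all assumptions, not code from the guide.

```python
import math
import re
from collections import Counter


def tokenize(text):
    """Lowercase the text and split it into alphanumeric tokens."""
    return re.findall(r"[a-z0-9]+", text.lower())


def bm25_scores(query, docs, k1=1.5, b=0.75):  # assumed parameter values
    """Return one BM25 score per document for the given query."""
    tokenized = [tokenize(doc) for doc in docs]
    n = len(tokenized)
    avg_len = sum(len(doc) for doc in tokenized) / n
    # Number of documents containing each term.
    doc_freq = Counter(term for doc in tokenized for term in set(doc))
    scores = []
    for doc in tokenized:
        tf = Counter(doc)
        norm = k1 * (1 - b + b * len(doc) / avg_len)  # length normalization
        score = 0.0
        for term in sorted(set(tokenize(query))):
            df = doc_freq[term]
            idf = math.log(1 + (n - df + 0.5) / (df + 0.5))
            score += idf * tf[term] * (k1 + 1) / (tf[term] + norm)
        scores.append(score)
    return scores


# Hypothetical data: neither chunk names the company it describes.
chunks = [
    "Revenue grew 3% over the previous quarter.",
    "Revenue grew 9% over the previous quarter.",
]
contexts = ["From the Acme report.", "From the Globex report."]

# Prepend each chunk's context before indexing it.
contextualized = [f"{ctx} {chunk}" for ctx, chunk in zip(contexts, chunks)]

plain_scores = bm25_scores("Acme revenue", chunks)
contextual_scores = bm25_scores("Acme revenue", contextualized)
```

Without context the two chunks tie, because neither mentions "Acme". With context prepended, the first chunk scores higher.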
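
The Text-to-SQL evals for syntax, row count, and data correctness can be approximated by running a generated query next to a reference query. This is a minimal sketch, assuming SQLite as the database; the `employees` table, the queries, and `evaluate_sql` are hypothetical and not taken from the guide.

```python
import sqlite3
from collections import Counter


def evaluate_sql(conn, generated, reference):
    """Hypothetical eval: compare a generated query with a reference query."""
    expected = conn.execute(reference).fetchall()
    try:
        actual = conn.execute(generated).fetchall()
    except (sqlite3.Error, sqlite3.Warning):
        # Syntax errors, unknown columns, and blocked writes all land here.
        return {"executes": False, "row_count": False, "data": False}
    return {
        "executes": True,
        "row_count": len(actual) == len(expected),
        # Compare as multisets so row order is ignored (an assumption).
        "data": Counter(actual) == Counter(expected),
    }


# Hypothetical schema and rows.
conn = sqlite3.connect(":memory:")
conn.executescript("""
    CREATE TABLE employees (name TEXT, dept TEXT);
    INSERT INTO employees VALUES ('Ana', 'eng'), ('Bo', 'eng'), ('Cy', 'sales');
""")
conn.execute("PRAGMA query_only = ON")  # reject writes from generated SQL

reference = "SELECT name FROM employees WHERE dept = 'eng'"
correct = evaluate_sql(conn, reference + " ORDER BY name DESC", reference)
wrong_column = evaluate_sql(
    conn, "SELECT dept FROM employees WHERE dept = 'eng'", reference
)
invalid = evaluate_sql(conn, "SELEC name FROM employees", reference)
```

The `wrong_column` case passes the row count check but fails the data check, which is why it helps to report each check separately.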
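
For knowledge graphs, entity resolution is what lets a multi-hop query cross from one extracted fact to the next. The following minimal sketch assumes extraction has already produced triples, and it uses a hand-written alias map in place of Claude-driven deduplication. The entities, relation names, and helper functions are hypothetical.

```python
from collections import defaultdict

# Hypothetical extracted triples; "Acme Corp" and "Acme" are the same entity.
TRIPLES = [
    ("A. Rivera", "works_at", "Acme Corp"),
    ("Acme", "headquartered_in", "Lisbon"),
]
# Assumed stand-in for the output of a deduplication step.
ALIASES = {"Acme Corp": "Acme"}


def build_graph(triples, aliases):
    """Map (subject, relation) to a set of objects, using canonical names."""
    graph = defaultdict(set)
    for subject, relation, obj in triples:
        graph[(aliases.get(subject, subject), relation)].add(aliases.get(obj, obj))
    return graph


def follow(graph, start, relations):
    """Walk a sequence of relations and return the entities reached."""
    frontier = {start}
    for relation in relations:
        frontier = {
            target for node in frontier for target in graph.get((node, relation), ())
        }
    return frontier


path = ["works_at", "headquartered_in"]
resolved = follow(build_graph(TRIPLES, ALIASES), "A. Rivera", path)
unresolved = follow(build_graph(TRIPLES, {}), "A. Rivera", path)
```

With the alias map the two-hop query reaches "Lisbon"; without it the walk stops at "Acme Corp" and returns an empty set.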
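
The deterministic half of content policy enforcement, turning JSON rules and extracted fields into a verdict with an audit trail, might look like the minimal sketch below. The ruleset follows the guide's rule language, and the sketch handles only single `eq` conditions; the two rules and their field names are sample data.

```python
import json
import operator

# Operator used by these rules, and action order (most severe first).
OPS = {"eq": operator.eq}
SEVERITY = ["block", "flag"]  # block = reject; flag = human review

# Hypothetical rules, standing in for a policy compiled to JSON.
RULESET = json.loads("""{
  "derived_fields": {},
  "rules": [
    {"id": "no-health-claims", "policy_ref": "1.1",
     "policy_text": "Social ads must not make health claims.",
     "action": "block",
     "scope": {"field": "channel", "op": "eq", "value": "social"},
     "when": {"field": "makes_health_claim", "op": "eq", "value": true}},
    {"id": "large-discount", "policy_ref": "1.2",
     "policy_text": "Social ads offering more than 80% off must be flagged for review.",
     "action": "flag",
     "scope": {"field": "channel", "op": "eq", "value": "social"},
     "when": {"field": "discount_over_80_pct", "op": "eq", "value": true}}
  ],
  "uncompilable": []
}""")


def evaluate(fields, context, ruleset):
    """Apply every rule and return the verdict plus a per-rule audit trail."""
    trail = []
    for rule in ruleset["rules"]:
        scope, when = rule["scope"], rule["when"]
        in_scope = OPS[scope["op"]]({**context, **fields}[scope["field"]], scope["value"])
        observed = fields.get(when["field"])
        undetermined = observed is None  # an undetermined field goes to human review
        trail.append({
            "rule": rule["id"],
            "observed": observed,
            "matched": in_scope and (undetermined or OPS[when["op"]](observed, when["value"])),
            "action": "flag" if undetermined else rule["action"],
        })
    triggered = {entry["action"] for entry in trail if entry["matched"]}
    # The most severe triggered action wins; otherwise the content is allowed.
    verdict = next((action for action in SEVERITY if action in triggered), "allow")
    return verdict, trail


# Hypothetical typed fields extracted from one ad creative, plus its placement context.
verdict, trail = evaluate(
    {"makes_health_claim": False, "discount_over_80_pct": True},
    {"channel": "social"},
    RULESET,
)
```

The same fields and context always yield the same verdict, and recording every rule, matched or not, means each decision can be traced to a rule ID.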

## Getting Started

To get started, navigate to a guide's directory and follow the instructions in its `guide.ipynb` file. Each guide is self-contained and includes the code, data, and evaluation scripts needed to reproduce its examples and experiments.
